A closer look at delegation
Video: A closer look at Delegation (6 min)
This video explores the first core competency of AI Fluency: Delegation. We explain that Delegation focuses on deciding what work to do yourself, what to collaborate on with AI, and how to distribute tasks effectively. We go over the three key components of Delegation:
- Problem Awareness: Understanding your goals and the work involved in achieving them
- Platform Awareness: Knowing what different AI systems can do
- Task Delegation: Strategically dividing work between you and AI
We also emphasize why effective Delegation requires both expertise in your field and an understanding of AI capabilities, and why it's essential for working effectively and efficiently with AI systems.
Key takeaways
- Delegation is about making thoughtful decisions about what work to do yourself, what to do together with AI, what to let AI handle independently, and how to distribute those tasks.
- Problem Awareness means clearly understanding your goals and the nature of the work before involving AI.
- Platform Awareness involves understanding the capabilities and limitations of different AI systems.
- Task Delegation is the process of thoughtfully distributing work between humans and AI to leverage the strengths of each.
- Effective Delegation requires both domain expertise and an understanding of AI capabilities.
- The goal isn't to automate everything, but to create the most effective human-AI partnership for any given task or goal.
Exercises
Analyze tasks with an AI assistant
Instructions:
-
Pick a simple task from your work or personal life (something fairly small like drafting an email, outlining a presentation, or planning a meeting or event).
-
Start a conversation with Claude
-
With Claude, share the task you are thinking about doing. E.g.
Hi Claude, I'm preparing how to [insert task] and want to discuss with you what a delegation plan may look like for figuring out which parts I should delegate to an AI like you vs. not. Can you help me with this?
-
Together, explore these questions:
- What is the overall vision for the task? What does a good result look like?
- What are the different bits of work needed to get there?
- Which of these bits of work require human expertise, creativity, or judgment?
- Note: When discussing these questions, have an actual conversation! Don't just make statements or list answers. Actually have a chat back and forth—you each may see something the other doesn't!
-
Work together to create a simple delegation plan that uses both your strengths and the AI's strengths.
Reflection
Before moving on, take a moment to consider:
- Think about a recent project where you worked with AI. How might your approach have been different with this Delegation framework in mind?
- What types of tasks in your work or studies do you think would benefit most from AI collaboration?
What's next
In the next lesson, you'll apply what you've learned about Delegation to a multi-step project that you'll work on throughout the rest of this course. You'll select a project that interests you, define your vision for it, break it down into tasks, and create a delegation plan that strategically divides work between you and AI (much like you practiced in this lesson). This project will serve as a practical canvas for applying all the AI Fluency competencies as you progress through the course.