A Closer Look at Discernment
This video explores Discernment, the AI Fluency competency focused on thoughtfully evaluating AI outputs, processes, and behaviors. Discernment is the flip side of Description: Description helps you communicate your intentions clearly, while Discernment helps you evaluate whether what you receive meets your needs. The video introduces three types of Discernment:
- Product Discernment: Evaluating the quality of AI outputs
- Process Discernment: Assessing how the AI approached the task
- Performance Discernment: Evaluating how the AI behaved during the interaction itself
Together, these skills help ensure that your AI collaboration remains guided by thoughtful human judgment.
Key takeaways
- Discernment is your ability to thoughtfully evaluate what AI produces, how it produces it, and how it behaves
- Product Discernment focuses on evaluating the quality of actual outputs (accuracy, appropriateness, coherence, relevance)
- Process Discernment assesses how the AI arrived at its output, looking for logical errors, lapses in attention, or inappropriate reasoning
- Performance Discernment evaluates how the AI behaves during the collaboration itself, including whether its communication style suits your needs
- Discernment works hand-in-hand with Description in a continuous feedback loop
- Even the most advanced AI systems benefit from human judgment and oversight
Exercises
Expert Discernment: Evaluating AI Responses in Your Domain
Activity Goal
Practice Product, Process, and Performance Discernment by evaluating AI-generated content in a domain where you have expertise, and notice how your knowledge strengthens your ability to critically assess AI outputs.
Instructions
Step 1: Return to Your Area of Expertise
Recall the topic you discussed with Claude in the earlier exercise (Lesson 2, Exercise 2: "Explore something you love"). This is a topic you know well and are passionate about.
Step 2: Ask for Multiple Explanations
Start a new conversation with Claude and ask it to generate three different explanations or analyses of a specific aspect of your expert topic. For example:
- If your topic was photography, you might ask for three different explanations of depth of field
- If your topic was cooking, you might ask for three different analyses of fermentation techniques
- If your topic was history, you might ask for three different perspectives on a specific historical event
Step 3: Apply Your Expert Discernment
Drawing on your expertise, carefully evaluate each of Claude's explanations:
Product Discernment:
- Which explanation contains the most accurate information?
- Are there any factual errors or misconceptions?
- Is the level of detail appropriate for someone learning about this topic?
Process Discernment:
- Does Claude follow logical reasoning in each explanation?
- Are there gaps in its analysis or thinking process?
- Does Claude make appropriate connections between concepts?
Performance Discernment:
- Is Claude attentive to your specific question and responsive to feedback and direction?
- Does Claude use terminology appropriate to the topic?
- How do the tone and style affect the clarity of each explanation?
Step 4: Provide Feedback and Refinement
Based on your evaluation:
- Identify the strongest explanation and tell Claude specifically why it's effective
- Identify the weakest explanation and provide specific feedback on what makes it problematic
- Work with Claude to create an improved version that addresses the issues you identified
Step 5: Reflection
Discuss with Claude (in the same chat):
- What specific knowledge allowed you to identify strengths or weaknesses?
- How might someone without your expertise struggle to discern the quality of these explanations?
- What does this experience teach you about the relationship between domain knowledge and effective Discernment?
For a more playful Discernment workout, try some of the "Game Night" suggestions in the final lesson ("Additional Activities").
Reflection
Before moving on, take a moment to consider:
- Which type of Discernment (Product, Process, or Performance) do you find most challenging to apply, and why?
- How does Discernment complement Description? How do they work together?
- What signals or patterns might indicate that an AI output requires closer scrutiny?
What’s next
In the next lesson, you'll apply both Description and Discernment to your overarching course project. You'll practice communicating effectively with AI and critically evaluating its outputs to produce results that draw on the best of both human and AI capabilities.