In this lesson

By the end, you’ll be able to:
  • Consolidate key learnings from the course
  • Connect AI Fluency to your continuing development

Video: Conclusion

Conclusion · 6 min

Summary

This concluding video revisits the AI Fluency Framework and brings together the key concepts explored throughout the course. We recap the four core competencies (the 4Ds): Delegation (deciding what work to do with AI versus independently), Description (communicating effectively with AI), Discernment (evaluating AI outputs and behaviors), and Diligence (ensuring responsible AI collaboration). We emphasize that these competencies apply across all three major ways of interacting with AI (Automation, Augmentation, and Agency) and that fluency develops through practice rather than overnight. We close with a reminder that AI systems are powerful but not magical; they're only as useful and safe as our thoughtful engagement enables them to be.

Key takeaways

  • AI Fluency develops through intentional practice of the four core competencies
  • Delegation emphasizes that our expertise and judgment remain the foundation of effective AI collaboration
  • Description involves clear communication that bridges our intentions and AI capabilities
  • Discernment requires thoughtful, critical evaluation of outputs so we can work within the system's constraints
  • Diligence ensures accountability, transparency, and responsibility in our AI work
  • The most powerful outcomes emerge when humans and AI build on each other's strengths
  • The framework is designed to remain relevant as AI systems continue to evolve

Exercises

Discuss the AI Fluency Course with Claude

Engage Claude in a meaningful conversation about this course and the AI Fluency Framework. To give Claude the context it needs, upload a copy of the framework from https://ringling.libguides.com/ai/framework.

Suggested conversation starters:

  • “I've just completed a course on AI Fluency covering Delegation, Description, Discernment, and Diligence. Let’s discuss how these competencies might apply to [my degree program or my job or whatever].”
  • “Let's explore how the AI Fluency Framework might evolve as AI capabilities advance. What new competencies might become important in the future?” If you do this one, reach out and let us know what you discover!
  • “Help me identify which of the 4D competencies I seem to understand well and which I might need to develop further, based on our conversation.”
  • “Here’s [some exercise you did in this course]. Let’s analyze it to improve my competencies.”

Reflection

The exercises above serve as the reflection component for this lesson. Use them to consolidate your learning and connect it to your ongoing development.

What’s next

Congratulations on completing the AI Fluency: Framework and Foundations course! This is just the beginning of your AI Fluency journey. As AI technologies continue to evolve, the competencies you've developed in Delegation, Description, Discernment, and Diligence will provide a lasting framework to guide your work with these systems.

Remember that fluency develops through practice. Each interaction with AI is an opportunity to refine your skills and deepen your understanding. By approaching AI as a thinking partner rather than just a tool, and by maintaining a commitment to effectiveness, efficiency, ethics, and safety, you're well-positioned to navigate the future of human-AI collaboration.

Keep exploring, experimenting, and reflecting on your AI interactions. The Additional activities lesson offers many more exercises to continue your journey.

We encourage you to share what you've learned with others (and us!), seek out diverse perspectives, and contribute to the ongoing conversation about how we can work with AI in ways that amplify human potential while respecting our values and responsibilities to each other. Thank you for your participation and engagement throughout this course!