In this lesson
By the end, you’ll be able to:
  • Define generative AI and how it differs from other AI types
  • Recognize the key characteristics and technological foundations of generative AI

Generative AI fundamentals

Summary

This video introduces generative AI, focusing on its ability to create new content rather than only analyze what already exists. We walk through how large language models (LLMs) like Claude work and the advances that made them possible: algorithmic breakthroughs such as the transformer architecture, vast training datasets, and powerful computing. We also explain how these systems learn through pre-training and fine-tuning, and discuss concepts such as context windows and emergent capabilities.
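
To make pre-training, fine-tuning, and context windows more concrete, here is a minimal sketch that swaps in a word-counting (n-gram) model for a transformer. It is a loose analogy, not how Claude or any other LLM is built. The function names, the tiny corpus, and the two-word context window are all hypothetical choices made for illustration.

```python
import random
from collections import Counter, defaultdict

# Assumption: a toy two-word window. Real LLM context windows are far larger.
CONTEXT_WINDOW = 2


def train(model, text):
    """Hypothetical helper: count which word follows each context in text."""
    tokens = text.split()
    for i in range(CONTEXT_WINDOW, len(tokens)):
        context = tuple(tokens[i - CONTEXT_WINDOW:i])
        model[context][tokens[i]] += 1


def generate(model, prompt, n_tokens, rng):
    """Hypothetical helper: extend prompt by sampling one word at a time."""
    tokens = prompt.split()
    for _ in range(n_tokens):
        # Only the last CONTEXT_WINDOW words influence the next choice.
        options = model.get(tuple(tokens[-CONTEXT_WINDOW:]))
        if not options:
            break  # stop at a context never seen during training
        words, weights = zip(*options.items())
        tokens.append(rng.choices(words, weights=weights)[0])
    return " ".join(tokens)


model = defaultdict(Counter)

# "Pre-training": learn general patterns from a (made-up) corpus.
train(model, "the cat sat on the mat . the dog sat on the rug .")

# "Fine-tuning": keep training the same model on narrower (made-up) data,
# which makes "rug" more likely than "mat" after "on the".
for _ in range(3):
    train(model, "a bird sat on the rug .")

print(generate(model, "the cat sat", 4, random.Random(0)))
```

Even this toy model can produce "the cat sat on the rug", a sentence that appears nowhere in its training text. That is the generative idea in miniature: it composes new output from learned patterns instead of labeling or retrieving existing content.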