In this lesson

By the end, you’ll be able to:
  • Understand the purpose and structure of the course
  • Recognize the importance of AI Fluency in today's world
  • Identify key components of your learning journey ahead
  • Set clear expectations for what you'll gain from this course

Introduction to AI Fluency

Introduction to AI Fluency · 4 min

Summary

Welcome! This video introduces the focus of the course: developing meaningful collaboration with AI rather than just learning about AI technology. The course explores how to build a lasting framework for working with AI systems, one that goes beyond simple, short-lived tips and tricks. We define AI Fluency as the ability to collaborate with AI in ways that are effective, efficient, ethical, and safe. We also outline the course structure, which covers each of the AI Fluency core competencies (the 4Ds) as well as key technical and practical concepts.

By the end of the course, you'll have a framework for thoughtful AI interaction, confidence in choosing when and how to work with AI effectively, practical collaboration skills, and the ability to evaluate and share AI-assisted work responsibly.

Key takeaways

  • This course focuses on human-AI collaboration, not just understanding AI as a technology
  • AI Fluency means engaging with AI systems effectively, efficiently, ethically, and safely
  • The AI Fluency Framework centers on the "4D" competencies of Delegation, Description, Discernment, and Diligence
  • The goal is to develop lasting skills that remain relevant as AI technology evolves
  • Effective AI collaboration requires both practical skills and a fundamental shift in how we think about working with AI

Exercises

Putting things into practice

You'll need access to a language model (5-10 minutes)

Throughout this course, you'll practice what you're learning by working directly with a language model. While our examples feature Claude (Anthropic's AI assistant), you're welcome to work with any language model you prefer. The principles and skills we'll explore apply across different AI systems.

Getting started is simple and free:

  • Claude: Visit claude.ai to create a free account
  • No paid subscription is required to complete course activities
  • You can also use another AI chatbot if you prefer

New to Claude? No worries! We'll provide clear guidance with each exercise to help you get started.

Reflection

Before moving on, take a moment to consider your own experiences with AI:

  • What challenges have you encountered when working with AI to achieve specific outcomes?
  • What possibilities for AI collaboration excite you most?
  • What do you hope to gain from this course?

What’s next

In the next lesson, we'll explore why AI Fluency matters in today's rapidly evolving technological landscape. We’ll introduce three key ways people collaborate with AI (Automation, Augmentation, and Agency) and the core competencies of the AI Fluency Framework: the "4Ds" of Delegation, Description, Discernment, and Diligence.