In this lesson

By the end, you’ll be able to:
  • Apply Description and Discernment skills to a real project
  • Engage in productive Description-Discernment feedback loops
  • Create results through human-AI collaboration that exceed what either could achieve alone

Exercises

Project execution with description-discernment loops

Now it's time to put everything you've learned into practice by working on the project you planned in Lesson 5, using the Description and Discernment skills you've been developing.

Step 1: Review your project plan

  • Pull up the project plan you created in Lesson 5
  • Quickly review your delegation decisions: which tasks would benefit from human expertise, which from AI capabilities, and which from collaboration
  • Feel free to refine your plan based on what you've learned since then

Step 2: Prepare your description approach

Start a conversation with Claude and explain the project you'll be working on together. Before diving into execution, plan how you'll approach Description:

  • Product Description: What specific outputs do you need from Claude for each task? What format, style, length, and level of detail are you looking for?
  • Process Description: How should Claude approach each task? Are there specific methods, frameworks, or steps you want it to follow?
  • Performance Description: What kind of collaborative behavior do you want from Claude during this project? Should it be concise or detailed, challenging or supportive, focused on ideas or analysis?

Discuss these questions with Claude to establish clear expectations for your collaboration.
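
If you like working in code, one way to keep all three kinds of Description in view is to record them as separate fields and combine them into an opening message. This is a minimal sketch, not part of the framework itself: the `Description` class, its field names, the message layout, and the sample newsletter task are all hypothetical.

```python
from dataclasses import dataclass


@dataclass
class Description:
    """Hypothetical container for one task's Description."""
    task: str
    product: str      # What output you need: format, style, length, detail
    process: str      # How Claude should approach the task
    performance: str  # How Claude should behave while collaborating

    def to_prompt(self) -> str:
        # Assumed layout: one labeled line per field
        return "\n".join([
            f"Task: {self.task}",
            f"Product: {self.product}",
            f"Process: {self.process}",
            f"Performance: {self.performance}",
        ])


# Hypothetical task, used only for illustration
plan = Description(
    task="Draft a newsletter article",
    product="About 400 words, friendly tone, short paragraphs",
    process="Propose an outline first, then write the draft",
    performance="Be concise and challenge weak arguments",
)
print(plan.to_prompt())
```

Because every field is required, leaving one out raises an error, which makes it harder to specify the output while forgetting the process or the behavior you want.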

Step 3: Execute your project using description-discernment loops

Now, work through your planned project tasks with Claude. For each task:

  1. Describe what you need clearly, using the Description skills you've learned:
    • Be specific about what you want (Product)
    • Guide how Claude should approach or think about the task (Process)
    • Specify how you want Claude to engage with you during the process (Performance)
  2. Discern the quality of what you receive:
    • Evaluate the output itself (Product Discernment)
    • Assess how Claude approached the task (Process Discernment)
    • Consider whether Claude's way of engaging with you suits what you need (Performance Discernment)
  3. Refine based on your discernment:
    • Provide feedback on what worked and what didn't
    • Clarify or adjust your description as needed
    • Request iterations until you're satisfied with the result
  4. Integrate your own expertise and judgment:
    • Add your unique perspective, creativity, or domain knowledge
    • Make the final decisions about what to keep, modify, or discard
    • Take responsibility for the final output

Repeat this Description-Discernment loop for each task until your project is complete.
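
The four steps above can be sketched as a loop for a single task. This is a rough illustration under stated assumptions: the function names, the `max_rounds` limit, and the stand-in functions are hypothetical, and no real AI service is called. In practice, `ask_ai` is your conversation with Claude, while `discern` and `integrate` are your own judgment.

```python
from typing import Callable, List, Tuple


def description_discernment_loop(
    description: str,
    ask_ai: Callable[[str], str],
    discern: Callable[[str], List[str]],
    integrate: Callable[[str], str],
    max_rounds: int = 5,  # Assumed cap so the loop always ends
) -> Tuple[str, int]:
    """Return the final output and the number of rounds used."""
    if max_rounds < 1:
        raise ValueError("max_rounds must be at least 1")
    for round_number in range(1, max_rounds + 1):
        draft = ask_ai(description)  # 1. Describe what you need
        feedback = discern(draft)    # 2. Discern: list any problems
        if not feedback:
            break                    # No problems left, stop iterating
        # 3. Refine: fold the feedback into the next description
        description += "\nFeedback: " + "; ".join(feedback)
    # 4. Integrate: you make the final call, even if the rounds ran out
    return integrate(draft), round_number


# Hypothetical stand-ins so the sketch runs on its own
def fake_ai(description: str) -> str:
    if "shorter" in description:
        return "Short summary."
    return "A long and rambling summary of the project."


def my_discernment(draft: str) -> List[str]:
    # Checks only length (Product Discernment) to keep the example small
    return ["make it shorter"] if len(draft.split()) > 5 else []


def my_integration(draft: str) -> str:
    return draft + " Reviewed by me."


result, rounds = description_discernment_loop(
    "Summarize the project.", fake_ai, my_discernment, my_integration
)
print(result, rounds)  # Short summary. Reviewed by me. 2
```

Integration sits outside the loop on purpose: however many rounds you run, the final decisions and responsibility for the output stay with you.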

Reflection

Before moving on, take a moment to consider:

  • What patterns did you notice in the types of descriptions that led to the best outcomes?
  • Which required more effort from you: Description or Discernment? Why do you think that was the case?
  • How did your actual project execution compare to your initial plan from Lesson 5? What adjustments did you make along the way?

What's next

In the next lesson, we'll explore the final competency in the AI Fluency Framework: Diligence. While Delegation, Description, and Discernment focus primarily on effectiveness and efficiency, Diligence addresses the ethical and safety aspects of working with AI. You'll learn how to ensure your AI collaborations are responsible, transparent, and accountable.