In this lesson

By the end, you’ll be able to:
  • Understand what AI Fluency means and why it matters as technology evolves rapidly
  • Recognize three emerging ways we collaborate with AI: Automation, Augmentation, and Agency

Why do we need AI Fluency?

This video explores what it means to be "fluent" with AI and why that fluency matters. We discuss how AI Fluency involves developing the practical skills, knowledge, insights, and values that help you interact with AI systems effectively, efficiently, ethically, and safely. We also introduce three ways people engage with AI:

  • Automation: The AI completes specific tasks based on your instructions.
  • Augmentation: You and the AI collaborate as partners in creative thinking and task execution.
  • Agency: You configure the AI to work independently on your behalf, establishing its knowledge and behavior patterns rather than only assigning it specific tasks.